# Research Agent Architecture

```mermaid
graph TD
    User[User] --> Agent[Research Agent]
    Agent --> Tools[Tools]

    Tools --> WebSearch[WebSearch]
    Tools --> Read[Read Files/Images]

    style Agent fill:#f9f,stroke:#333,stroke-width:3px
    style Tools fill:#bbf,stroke:#333,stroke-width:2px
```
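
The layering in this diagram can be sketched in plain Python: the user talks only to the agent, and the agent reaches `WebSearch` and `Read` only through the tools layer. This is a minimal sketch, not the SDK's API. The classes `Tools` and `ResearchAgent`, the functions `web_search` and `read_file`, and the `file:` routing rule are hypothetical, and image reading is left out.

```python
from dataclasses import dataclass
from pathlib import Path
from typing import Callable, Dict


def web_search(query: str) -> str:
    """Hypothetical stand-in for WebSearch: returns canned text, makes no network call."""
    return f"results for: {query}"


def read_file(path: str) -> str:
    """Hypothetical stand-in for Read: handles text files only, not images."""
    return Path(path).read_text(encoding="utf-8")


@dataclass
class Tools:
    """Hypothetical tools layer: maps a tool name to its implementation."""

    registry: Dict[str, Callable[[str], str]]

    def call(self, name: str, arg: str) -> str:
        if name not in self.registry:
            raise KeyError(f"unknown tool: {name}")
        return self.registry[name](arg)


@dataclass
class ResearchAgent:
    """Hypothetical agent: depends on the tools layer, not on individual tools."""

    tools: Tools

    def handle(self, query: str) -> str:
        # Assumption: a fixed prefix rule stands in for the agent's tool choice.
        prefix = "file:"
        if query.startswith(prefix):
            return self.tools.call("Read", query[len(prefix):])
        return self.tools.call("WebSearch", query)


agent = ResearchAgent(Tools({"WebSearch": web_search, "Read": read_file}))
print(agent.handle("mermaid syntax"))  # prints "results for: mermaid syntax"
```

In this sketch, a new tool is registered with one more entry in `registry`, and the agent selects it by name.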

# Communication Flow Diagram

```mermaid
sequenceDiagram
    participant User
    participant Agent
    participant Tools

    User->>Agent: Query

    loop Until Complete
        Agent->>Agent: Think
        Agent->>Tools: Search/Read
        Tools-->>Agent: Results
    end

    Agent-->>User: Answer
```
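
The `Until Complete` loop can be sketched as a think, call, observe cycle. This is a minimal sketch under stated assumptions, not the SDK's implementation. `ToolCall`, `Answer`, `run_agent`, `scripted_think`, the stub tools, and the `max_steps` cap are all hypothetical, and a scripted function replaces the agent's real reasoning so the example runs offline.

```python
from dataclasses import dataclass
from typing import Callable, Dict, List, Union


@dataclass
class ToolCall:
    """Hypothetical: the agent asks for a Search or Read."""

    name: str
    arg: str


@dataclass
class Answer:
    """Hypothetical: the agent is done and replies to the user."""

    text: str


Step = Union[ToolCall, Answer]


def run_agent(
    query: str,
    think: Callable[[str, List[str]], Step],
    tools: Dict[str, Callable[[str], str]],
    max_steps: int = 10,  # Assumption: a cap so the loop always terminates.
) -> str:
    results: List[str] = []
    for _ in range(max_steps):
        step = think(query, results)  # Agent ->> Agent: Think
        if isinstance(step, Answer):
            return step.text  # Agent -->> User: Answer
        # Agent ->> Tools: Search/Read, then Tools -->> Agent: Results
        results.append(tools[step.name](step.arg))
    raise RuntimeError("no answer within max_steps")


def scripted_think(query: str, results: List[str]) -> Step:
    """Hypothetical stand-in for reasoning: search, read the hit, then answer."""
    if len(results) == 0:
        return ToolCall("Search", query)
    if len(results) == 1:
        return ToolCall("Read", results[0])
    return Answer(results[-1])


# Hypothetical stub tools that return canned values.
stub_tools = {
    "Search": lambda query: "notes.txt",
    "Read": lambda path: f"contents of {path}",
}

print(run_agent("find my notes", scripted_think, stub_tools))  # prints "contents of notes.txt"
```

The diagram does not say how completion is decided. This sketch assumes the `Think` step makes that call after seeing all results so far.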